# Amazon Redshift Data API — Action Reference

Endpoint: `https://redshift-data.${AWS_DEFAULT_REGION}.amazonaws.com/`. All calls are `POST /` with:

```
Content-Type: application/x-amz-json-1.1
X-Amz-Target: RedshiftData.<Action>
Authorization: placeholder    # the runtime replaces this with a real AWS request signature
```

(For reference: the AWS CLI's `aws redshift-data <action>` wraps these same shapes with kebab-case
flags, but it is not available in this runtime — use the raw HTTP form shown here.) Official docs:
`https://docs.aws.amazon.com/redshift-data/latest/APIReference/`.
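
A minimal sketch of that raw HTTP form using only the Python standard library. The helper names
`build_request` and `call` are hypothetical, and the sketch assumes the runtime swaps in the real
signature as the header comment above describes.

```python
import json
import os
import urllib.request


def build_request(action, body, region=None):
    """Hypothetical helper: build the POST / request for one Data API action."""
    region = region or os.environ["AWS_DEFAULT_REGION"]
    return urllib.request.Request(
        f"https://redshift-data.{region}.amazonaws.com/",
        data=json.dumps(body).encode("utf-8"),
        headers={
            "Content-Type": "application/x-amz-json-1.1",
            "X-Amz-Target": f"RedshiftData.{action}",
            # Assumption: the runtime replaces this value with a real signature.
            "Authorization": "placeholder",
        },
        method="POST",
    )


def call(action, body):
    """Hypothetical helper: send the request and return the decoded JSON response."""
    with urllib.request.urlopen(build_request(action, body)) as resp:
        return json.load(resp)
```

`urlopen` raises `urllib.error.HTTPError` on 4xx/5xx responses; read the exception's body to see the
service's error details.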

## Table of contents

- [Connection fields](#connection-fields)
- [ExecuteStatement](#executestatement)
- [BatchExecuteStatement](#batchexecutestatement)
- [DescribeStatement](#describestatement)
- [GetStatementResult](#getstatementresult)
- [CancelStatement](#cancelstatement)
- [ListStatements](#liststatements)
- [ListDatabases / ListSchemas / ListTables / DescribeTable](#catalog-actions)
- [SqlParameter](#sqlparameter)
- [ColumnMetadata](#columnmetadata)
- [Field typing in results](#field-typing-in-results)
- [Sessions](#sessions)
- [Quotas](#quotas)
- [IAM permissions](#iam-permissions)

---

## Connection fields

Every action that connects to the database accepts exactly **one** target and one auth method:

- **`ClusterIdentifier`** (`--cluster-identifier`) — Provisioned cluster. Pair with `DbUser` or `SecretArn`.
- **`WorkgroupName`** (`--workgroup-name`) — Serverless. Auth is IAM; optionally pair with `SecretArn`.
- **`DbUser`** (`--db-user`) — Temp credentials via `GetClusterCredentials`. Provisioned only.
- **`SecretArn`** (`--secret-arn`) — Secrets Manager secret with `{username,password}`. Either target.
- **`Database`** (`--database`) — Required. The database to connect through.

Passing both `ClusterIdentifier` and `WorkgroupName`, or a `DbUser` with a `WorkgroupName`, returns
`ValidationException`.
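
These rules can be checked client-side before a call is made. A minimal sketch; the function
`connection_fields` and its argument names are hypothetical, and it mirrors only the rules listed in
this section.

```python
def connection_fields(database, cluster=None, workgroup=None, db_user=None, secret_arn=None):
    """Hypothetical helper: return the connection fields for a request body."""
    if (cluster is None) == (workgroup is None):
        raise ValueError("pass exactly one of cluster or workgroup")
    if db_user is not None and workgroup is not None:
        raise ValueError("DbUser is valid for provisioned clusters only")
    if db_user is not None and secret_arn is not None:
        raise ValueError("pass one auth method: db_user or secret_arn")
    fields = {
        "ClusterIdentifier": cluster,
        "WorkgroupName": workgroup,
        "Database": database,
        "DbUser": db_user,
        "SecretArn": secret_arn,
    }
    # Omit unset fields instead of sending JSON nulls.
    return {key: value for key, value in fields.items() if value is not None}
```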

## ExecuteStatement

Request:

```json
{
  "ClusterIdentifier": "my-cluster", "Database": "dev", "DbUser": "me",
  "Sql": "SELECT * FROM t WHERE id = :id",
  "Parameters": [{"name": "id", "value": "42"}],
  "StatementName": "lookup-t",
  "WithEvent": false,
  "ClientToken": "c2f0...-idempotency-uuid",
  "ResultFormat": "JSON",
  "SessionId": "optional-existing-session",
  "SessionKeepAliveSeconds": 300
}
```

Response:
`{"Id": "...", "ClusterIdentifier", "WorkgroupName", "Database", "DbUser", "DbGroups", "CreatedAt", "SecretArn", "SessionId"}`
(`ClusterIdentifier` for provisioned, `WorkgroupName` for Serverless — only the one you connected
with is returned).

- `WithEvent: true` publishes an EventBridge event when the statement finishes.
- `ClientToken` is an idempotency key (1–64 chars) — a retry with the same token within 8 hours
  returns the original `Id` instead of running twice.
- `ResultFormat`: `JSON` (default) or `CSV`. CSV results are fetched with `GetStatementResultV2`.
- `SessionKeepAliveSeconds` (0–86400) opens a reusable session; pass the returned `SessionId` on
  later calls to run in the same session (reuses temp tables, `SET` state, etc.).
- `StatementName` max length is 500.
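
The idempotency guarantee holds only if the retry reuses the token. A minimal sketch, assuming a
hypothetical `call(action, body)` that sends one request, returns the decoded JSON, and raises
`ConnectionError` or `TimeoutError` on transient failures; `execute_once` and the backoff schedule
are illustrative.

```python
import time
import uuid


def execute_once(call, conn, sql, attempts=3, sleep=time.sleep):
    """Hypothetical helper: submit `sql`, retrying with one fixed ClientToken."""
    # Generate the token outside the loop so every attempt sends the same one.
    # A UUID string is 36 characters, inside the 1-64 limit.
    body = {**conn, "Sql": sql, "ClientToken": str(uuid.uuid4())}
    for attempt in range(attempts):
        try:
            return call("ExecuteStatement", body)["Id"]
        except (ConnectionError, TimeoutError):  # assumption: how `call` signals transient failures
            if attempt == attempts - 1:
                raise
            sleep(2 ** attempt)
```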

## BatchExecuteStatement

Same connection fields plus:

```json
{"Sqls": ["CREATE TEMP TABLE tmp AS SELECT 1", "SELECT * FROM tmp"], "StatementName": "batch"}
```

Runs up to 40 statements as a single transaction. The response carries the parent `{"Id": "..."}`.
Calling `DescribeStatement` with the parent `Id` returns a `SubStatements[]` array; each
sub-statement has its own `Id` for `GetStatementResult` (the parent ID with a `:1`, `:2`, ... suffix).

`Parameters` is accepted on batch too: one array shared by every statement in the batch. Each
statement can use a subset, but every parameter must be referenced by at least one statement.
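
A minimal sketch of both rules: checking that every shared parameter is referenced, and fetching
results through the sub-statement IDs. Both function names are hypothetical, as is
`call(action, body)`, which is assumed to send one request and return the decoded JSON.

```python
import re


def unused_parameters(sqls, parameters):
    """Hypothetical pre-check: names that no statement references as :name."""
    unused = []
    for param in parameters:
        # The lookbehind skips `::type` casts. String literals and comments are not parsed.
        pattern = re.compile(r"(?<!:):" + re.escape(param["name"]) + r"\b")
        if not any(pattern.search(sql) for sql in sqls):
            unused.append(param["name"])
    return unused


def batch_first_pages(call, parent_id):
    """Hypothetical helper: first result page per sub-statement that has a result set."""
    desc = call("DescribeStatement", {"Id": parent_id})
    if desc["Status"] != "FINISHED":
        raise RuntimeError(f"batch is {desc['Status']}: {desc.get('Error', '')}")
    return {
        sub["Id"]: call("GetStatementResult", {"Id": sub["Id"]})
        for sub in desc["SubStatements"]
        if sub.get("HasResultSet")
    }
```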

## DescribeStatement

Request: `{"Id": "..."}`.

Response:

```json
{
  "Id": "...", "Status": "FINISHED", "ClusterIdentifier": "...", "Database": "dev",
  "CreatedAt": 1716000000.0, "UpdatedAt": 1716000005.0,
  "Duration": 3141592653, "ResultRows": 1234, "ResultSize": 65536,
  "HasResultSet": true, "RedshiftPid": 12345, "RedshiftQueryId": 678,
  "QueryString": "SELECT ...", "QueryParameters": [...],
  "Error": "", "SubStatements": [{"Id": "...", "Status": "FINISHED", "HasResultSet": true, ...}],
  "SessionId": "..."
}
```

- `Status`: `SUBMITTED` → `PICKED` → `STARTED` → one of `FINISHED` / `FAILED` / `ABORTED`.
- `Duration` is **nanoseconds**.
- `ResultRows` is `-1` until the statement finishes.
- `HasResultSet: false` for DDL/DML (INSERT, UPDATE, CREATE, etc.) — nothing to fetch.
- `Error` is empty on success; carries the SQL error message on `FAILED`.
- `RedshiftQueryId` cross-references `SYS_QUERY_HISTORY` / `STL_QUERY` for query tuning.
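
The status sequence above lends itself to a polling loop. A minimal sketch, assuming a hypothetical
`call(action, body)` that sends one request and returns the decoded JSON; the function names, the
timeout, and the backoff values are illustrative choices.

```python
import time


def wait_for_statement(call, statement_id, timeout=300.0, sleep=time.sleep):
    """Hypothetical helper: poll until the statement reaches a terminal status."""
    deadline = time.monotonic() + timeout
    delay = 0.25  # assumption: starting poll interval in seconds
    while True:
        desc = call("DescribeStatement", {"Id": statement_id})
        status = desc["Status"]
        if status == "FINISHED":
            return desc
        if status in ("FAILED", "ABORTED"):
            raise RuntimeError(f"{status}: {desc.get('Error', '')}")
        if time.monotonic() >= deadline:
            raise TimeoutError(f"statement still {status} after {timeout} s")
        sleep(delay)
        delay = min(delay * 2, 5.0)  # exponential backoff, capped at 5 s


def duration_seconds(desc):
    """Convert the nanosecond Duration field to seconds."""
    return desc["Duration"] / 1e9
```

A client-side timeout only stops the polling; the statement keeps running until it ends or is
canceled.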

## GetStatementResult

Request: `{"Id": "...", "NextToken": "..."}`.

Response:

```json
{
  "ColumnMetadata": [{"name": "id", "typeName": "int8", "nullable": 0, ...}],
  "Records": [
    [{"longValue": 42}, {"stringValue": "foo"}, {"isNull": true}]
  ],
  "TotalNumRows": 1234,
  "NextToken": "..."
}
```

For sub-statements of a batch, pass the **sub-statement's** `Id`.
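
A minimal sketch of paging through a JSON result set with `NextToken`. The names `fetch_all` and
`call(action, body)` (one request in, decoded JSON out) are hypothetical.

```python
def fetch_all(call, statement_id):
    """Hypothetical helper: return (column names, raw records) across all pages."""
    columns, records = None, []
    body = {"Id": statement_id}  # the first request carries no NextToken
    while True:
        page = call("GetStatementResult", body)
        if columns is None:
            # Read the column names once, from the first page.
            columns = [col["name"] for col in page["ColumnMetadata"]]
        records.extend(page["Records"])
        token = page.get("NextToken")
        if not token:
            return columns, records
        body = {"Id": statement_id, "NextToken": token}
```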

`GetStatementResultV2` takes the same request and is required when the statement was submitted with
`ResultFormat: "CSV"`. Its `Records` is an array of `{"CSVRecords": "<csv text>"}` chunks (~1 MB
each, up to 15 MB per page; `NextToken` pages the rest), plus a top-level `"ResultFormat": "CSV"`.
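
The CSV variant can be sketched as follows. It collects the chunks in order across all pages.
`fetch_csv_chunks` and `call(action, body)` are hypothetical names.

```python
def fetch_csv_chunks(call, statement_id):
    """Hypothetical helper: collect every CSV chunk."""
    chunks = []
    body = {"Id": statement_id}
    while True:
        page = call("GetStatementResultV2", body)
        chunks.extend(record["CSVRecords"] for record in page["Records"])
        token = page.get("NextToken")
        if not token:
            break
        body = {"Id": statement_id, "NextToken": token}
    return chunks
```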

## CancelStatement

Request: `{"Id": "..."}`. Response: `{"Status": true}`. Cancellation is best-effort: the response
does not guarantee the query stopped. Verify with `DescribeStatement`; a canceled statement ends in
`ABORTED`.
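
A minimal cancel-then-verify sketch. `cancel_and_confirm`, `call(action, body)`, and the polling
budget are hypothetical.

```python
import time

TERMINAL = {"FINISHED", "FAILED", "ABORTED"}


def cancel_and_confirm(call, statement_id, checks=10, interval=1.0, sleep=time.sleep):
    """Hypothetical helper: request cancellation and return the terminal status."""
    call("CancelStatement", {"Id": statement_id})
    for _ in range(checks):
        status = call("DescribeStatement", {"Id": statement_id})["Status"]
        if status in TERMINAL:
            return status  # FINISHED here means the query completed before the cancel took effect
        sleep(interval)
    raise TimeoutError(f"no terminal status after {checks} checks")
```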

## ListStatements

Request:

```json
{"StatementName": "prefix", "Status": "FINISHED", "RoleLevel": true, "MaxResults": 50, "NextToken": "...", "Database": "dev", "ClusterIdentifier": "..."}
```

- `StatementName` matches by **prefix** (case-sensitive).
- `Status`: `SUBMITTED`, `PICKED`, `STARTED`, `FINISHED`, `FAILED`, `ABORTED`, `ALL`. If omitted,
  only finished statements are returned.
- `RoleLevel` defaults to `true` (statements run by any session assuming the same IAM role); `false`
  restricts to the current IAM session.
- `MaxResults`: 0–100.
- Response:
  `{"Statements": [{"Id", "QueryString", "QueryStrings", "Status", "StatementName", "CreatedAt", "UpdatedAt", "QueryParameters", "IsBatchStatement", "SessionId", "SecretArn", "ResultFormat"}], "NextToken"}`.
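
Because the default hides unfinished work, finding in-flight statements needs an explicit `Status`.
A minimal sketch that requests `ALL` and filters client-side; `active_statement_ids` and
`call(action, body)` are hypothetical names.

```python
ACTIVE = {"SUBMITTED", "PICKED", "STARTED"}


def active_statement_ids(call, prefix):
    """Hypothetical helper: yield IDs of unfinished statements whose name starts with `prefix`."""
    # RoleLevel False limits the listing to the current IAM session.
    body = {"StatementName": prefix, "Status": "ALL", "RoleLevel": False, "MaxResults": 100}
    while True:
        page = call("ListStatements", body)
        for statement in page["Statements"]:
            if statement["Status"] in ACTIVE:
                yield statement["Id"]
        token = page.get("NextToken")
        if not token:
            return
        body = {**body, "NextToken": token}
```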

## Catalog actions

All take the connection fields plus pagination (`MaxResults`, `NextToken`):

- **`ListDatabases`** — `{"Databases": ["dev", "prod", ...]}`
- **`ListSchemas`** — `SchemaPattern`, `ConnectedDatabase` — `{"Schemas": ["public", ...]}`
- **`ListTables`** — `SchemaPattern`, `TablePattern`, `ConnectedDatabase` — `{"Tables": [{"name", "schema", "type"}]}`
- **`DescribeTable`** — `Schema`, `Table`, `ConnectedDatabase` — `{"TableName", "ColumnList": [ColumnMetadata...]}`

Patterns use SQL `LIKE` wildcards (`%`, `_`). `ConnectedDatabase` lets you browse a different
database than the one you connect through (cross-database queries). `DescribeTable` is paginated — a
table with many columns can span pages.
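
A minimal sketch of a paginated `DescribeTable`. It takes `Database` as the database to connect
through. `table_columns`, its arguments, and `call(action, body)` are hypothetical.

```python
def table_columns(call, auth, database, schema, table):
    """Hypothetical helper: return every ColumnMetadata entry for one table.

    `auth` holds the target and auth fields, e.g. {"WorkgroupName": "..."}.
    """
    body = {
        **auth,
        "Database": database,  # database to connect through
        "Schema": schema,
        "Table": table,
    }
    columns = []
    while True:
        page = call("DescribeTable", body)
        columns.extend(page["ColumnList"])
        token = page.get("NextToken")
        if not token:
            return columns
        body = {**body, "NextToken": token}
```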

## SqlParameter

`Parameters` is an array of `{"name": "x", "value": "..."}`. The SQL references them as `:x`. All
values are **strings**; Redshift casts them to the column's type. NULL cannot be passed as a
parameter — use a literal `NULL` in the SQL.

```json
"Parameters": [
  {"name": "start", "value": "2024-01-01"},
  {"name": "limit", "value": "100"}
]
```

Parameter names are case-sensitive and must match `[0-9a-zA-Z_]+`.
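
A minimal sketch that applies the naming, string, and NULL rules when building the array. The
function `sql_parameters` is hypothetical, and it assumes `str()` yields a form Redshift can cast,
which holds for the integer and date used here.

```python
import re
from datetime import date

NAME_PATTERN = re.compile(r"[0-9a-zA-Z_]+")


def sql_parameters(values):
    """Hypothetical helper: turn a dict into a Parameters array."""
    params = []
    for name, value in values.items():
        if not NAME_PATTERN.fullmatch(name):
            raise ValueError(f"invalid parameter name: {name!r}")
        if value is None:
            raise ValueError(f"{name}: use a literal NULL in the SQL instead")
        # Assumption: str(value) is a representation Redshift can cast.
        params.append({"name": name, "value": str(value)})
    return params


# Builds the same array as the JSON example above.
example = sql_parameters({"start": date(2024, 1, 1), "limit": 100})
```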

## ColumnMetadata

```json
{
  "name": "id", "label": "id", "typeName": "int8",
  "nullable": 0, "precision": 19, "scale": 0, "length": 0,
  "columnDefault": null, "isCaseSensitive": false, "isCurrency": false,
  "isSigned": true, "schemaName": "public", "tableName": "events"
}
```

`typeName` is the Redshift/Postgres type name: `int2`/`int4`/`int8`, `float4`/`float8`, `numeric`,
`varchar`/`bpchar`/`text`, `bool`, `date`, `time`/`timetz`, `timestamp`/`timestamptz`, `super`,
`geometry`, `hllsketch`, `varbyte`. `nullable` is `0` (NOT NULL) or `1`.

## Field typing in results

Each cell in `Records[]` is a single-key object whose key tells you the JSON type:

- **`stringValue`** (string): varchar, char, text, date, timestamp, numeric, super
- **`longValue`** (integer): int2, int4, int8
- **`doubleValue`** (floating-point number): float4, float8
- **`booleanValue`** (boolean): bool
- **`blobValue`** (base64 string): varbyte
- **`isNull`** (`true`): any NULL

Timestamps come back as `stringValue` in `YYYY-MM-DD HH:MM:SS[.ffffff]` form (no `T`, no zone for
`timestamp`; with offset for `timestamptz`). `super` (semi-structured) comes back as a JSON string
in `stringValue`.
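
Since several types share `stringValue`, decoding needs the column's `typeName` as well as the cell
key. A minimal sketch; `decode_cell` and `decode_row` are hypothetical, and types it does not handle
(including `timestamptz`) are returned as the raw string.

```python
import base64
import json
from datetime import date, datetime
from decimal import Decimal


def decode_cell(cell, type_name):
    """Hypothetical helper: convert one single-key cell into a Python value."""
    if cell.get("isNull"):
        return None
    ((key, value),) = cell.items()  # exactly one key per cell
    if key == "blobValue":
        return base64.b64decode(value)
    if key != "stringValue":
        return value  # longValue, doubleValue, booleanValue are already typed
    if type_name == "numeric":
        return Decimal(value)  # keeps exact precision, unlike float
    if type_name == "date":
        return date.fromisoformat(value)
    if type_name == "timestamp":
        # The fractional part is optional; %f accepts 1 to 6 digits.
        fmt = "%Y-%m-%d %H:%M:%S.%f" if "." in value else "%Y-%m-%d %H:%M:%S"
        return datetime.strptime(value, fmt)
    if type_name == "super":
        return json.loads(value)
    return value


def decode_row(columns, record):
    """Pair each cell with its ColumnMetadata entry and return a dict."""
    return {col["name"]: decode_cell(cell, col["typeName"]) for col, cell in zip(columns, record)}
```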

## Sessions

Pass `SessionKeepAliveSeconds` on `ExecuteStatement` / `BatchExecuteStatement` to open a reusable
session. The response carries a `SessionId`. Later calls that pass the same `SessionId` reuse the
connection — temp tables, `SET search_path`, `SET statement_timeout`, etc. persist. When you pass
`SessionId`, you may omit the connection fields (they're implied).

Sessions time out after `SessionKeepAliveSeconds` of inactivity (max 24 h). They also have a hard
24 h lifetime, after which in-progress queries are killed. A session runs one query at a time, so
wait for the previous statement to finish before submitting the next with the same `SessionId`. The
limit is 500 sessions per cluster/workgroup; exceeding it returns `ActiveSessionsExceededException`.
There is no explicit close action: stop using the session and let it time out.
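
A minimal sketch of running statements serially in one session. `run_in_session` is hypothetical, as
are its two callbacks: `call(action, body)` sends one request and returns the decoded JSON, and
`wait(statement_id)` blocks until that statement reaches a terminal status.

```python
def run_in_session(call, wait, conn, statements, keep_alive=300):
    """Hypothetical helper: run `statements` in order and return their IDs."""
    ids = []
    session_id = None
    for sql in statements:
        if session_id is None:
            # First call: full connection fields, and open the session.
            body = {**conn, "SessionKeepAliveSeconds": keep_alive, "Sql": sql}
        else:
            # Later calls: the session implies the connection fields.
            body = {"SessionId": session_id, "Sql": sql}
        resp = call("ExecuteStatement", body)
        session_id = session_id or resp["SessionId"]
        wait(resp["Id"])  # one query at a time per session
        ids.append(resp["Id"])
    return ids
```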

## Quotas

- **Active statements (`SUBMITTED`/`STARTED`)** — 500 per cluster / workgroup
- **Query string size** — 100 KB
- **Result size** — 500 MB after gzip compression (use `LIMIT` or `UNLOAD` to S3 for larger)
- **Result row size** — 64 KB
- **Result retention** — 24 hours
- **Statement duration** — 24 hours
- **Statements per `BatchExecuteStatement`** — 40
- **`ClientToken` idempotency window** — 8 hours
- **Sessions** — 500 per cluster / workgroup, 24 h max lifetime, one query at a time
- **API rate (TPS, non-adjustable)** — `DescribeStatement` 100 · `ExecuteStatement` 30 · `GetStatementResult` 20 · `BatchExecuteStatement` 20 · all other actions 3
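
The query-size and batch-size quotas can be checked before submitting. A minimal sketch;
`quota_problems` is hypothetical, and it flags any query string over the 100 KB limit, counted
conservatively as 100,000 UTF-8 bytes.

```python
MAX_SQL_BYTES = 100_000  # 100 KB query string limit, counted conservatively
MAX_BATCH_STATEMENTS = 40


def quota_problems(sqls):
    """Hypothetical pre-check: list the quota violations in a batch."""
    problems = []
    if len(sqls) > MAX_BATCH_STATEMENTS:
        problems.append(f"{len(sqls)} statements exceeds {MAX_BATCH_STATEMENTS}")
    for index, sql in enumerate(sqls, start=1):
        size = len(sql.encode("utf-8"))  # bytes, not characters
        if size > MAX_SQL_BYTES:
            problems.append(f"statement {index} is {size} bytes")
    return problems
```

Splitting an oversized batch into several calls gives up the single-transaction guarantee, so the
sketch reports the problem instead of splitting automatically.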

## IAM permissions

The calling identity needs, depending on setup:

- `redshift-data:ExecuteStatement`, `:DescribeStatement`, `:GetStatementResult`, `:CancelStatement`,
  `:ListStatements`, `:ListDatabases`, `:ListSchemas`, `:ListTables`, `:DescribeTable`,
  `:BatchExecuteStatement` — on the cluster or workgroup ARN.
- **Provisioned + `DbUser`:** `redshift:GetClusterCredentials` (or `GetClusterCredentialsWithIAM`)
  on `dbuser:<region>:<account>:<cluster>/<dbuser>` and `dbname:.../<database>`.
- **Serverless:** `redshift-serverless:GetCredentials` on the workgroup ARN.
- **Secrets Manager:** `secretsmanager:GetSecretValue` on the secret ARN.

A `ValidationException` about credentials usually means the `redshift-data:*` permission is present
but the credential-retrieval permission isn't.
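
A minimal sketch of a policy for the provisioned + `DbUser` case that grants both kinds of
permission. The function `provisioned_policy` is hypothetical. It takes the cluster, `dbuser` and
`dbname` resources as arguments.

```python
def provisioned_policy(cluster_arn, dbuser_arn, dbname_arn):
    """Hypothetical helper: IAM policy document for running and reading statements."""
    return {
        "Version": "2012-10-17",
        "Statement": [
            {   # Actions that run statements.
                "Effect": "Allow",
                "Action": ["redshift-data:ExecuteStatement", "redshift-data:BatchExecuteStatement"],
                "Resource": cluster_arn,
            },
            {   # Actions that read, cancel and list statements.
                "Effect": "Allow",
                "Action": [
                    "redshift-data:DescribeStatement",
                    "redshift-data:GetStatementResult",
                    "redshift-data:CancelStatement",
                    "redshift-data:ListStatements",
                ],
                "Resource": cluster_arn,
            },
            {   # Credential retrieval, the permission that is easy to miss.
                "Effect": "Allow",
                "Action": "redshift:GetClusterCredentials",
                "Resource": [
                    dbuser_arn,
                    dbname_arn,
                ],
            },
        ],
    }
```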
